# rust-analyzer-lsp

Rust language server (rust-analyzer) for Claude Code, providing code intelligence and analysis for Rust source files.

## Supported Extensions
`.rs`

## Installation

### Via rustup (recommended)
```bash
rustup component add rust-analyzer
```
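
After installing, it may help to confirm that the binary is on `PATH` and actually runs. This minimal sketch assumes the plugin launches the server under the name `rust-analyzer`. The `check_rust_analyzer` helper and its messages are hypothetical.

```bash
# Hypothetical helper: report whether a working binary is reachable on PATH.
# Assumption: the server is launched under the name "rust-analyzer".
check_rust_analyzer() {
  local bin="${1:-rust-analyzer}"

  # Step 1: the name must resolve to a command.
  if ! command -v "$bin" >/dev/null 2>&1; then
    echo "missing: $bin is not on PATH"
    return 1
  fi

  # Step 2: the command must run successfully, not merely exist.
  if ! "$bin" --version >/dev/null 2>&1; then
    echo "broken: $bin was found but failed to run"
    return 1
  fi

  echo "ok: $(command -v "$bin")"
}

check_rust_analyzer || echo "Try: rustup component add rust-analyzer"
```

The second step matters because rustup can place a `rust-analyzer` proxy on `PATH` even when the component is not installed for the active toolchain. In that case `command -v` succeeds but the server does not start.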

### Via Homebrew (macOS)
```bash
brew install rust-analyzer
```

### Via package manager (Linux)
```bash
# Ubuntu/Debian (package availability depends on the release)
sudo apt install rust-analyzer

# Arch Linux
sudo pacman -S rust-analyzer
```

### Manual download
Download the pre-built binary for your platform from the [releases page](https://github.com/rust-lang/rust-analyzer/releases), extract it, make it executable, and place it in a directory on your `PATH`.
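
On Linux or macOS, a manual install can be sketched as follows. The asset naming pattern (`rust-analyzer-<arch>-<os>.gz`), a glibc-based Linux system, and the `~/.local/bin` destination are assumptions, so check the asset names against the releases page first. Both function names are hypothetical.

```bash
# Hypothetical helper: map "uname -s" and "uname -m" values to an asset name.
# Assumption: assets are named rust-analyzer-<arch>-<os>.gz, and Linux uses glibc.
asset_name() {
  local os arch
  case "$1" in
    Linux) os="unknown-linux-gnu" ;;
    Darwin) os="apple-darwin" ;;
    *) echo "unsupported OS: $1" >&2; return 1 ;;
  esac
  case "$2" in
    x86_64) arch="x86_64" ;;
    arm64 | aarch64) arch="aarch64" ;; # macOS reports arm64, Linux reports aarch64
    *) echo "unsupported architecture: $2" >&2; return 1 ;;
  esac
  echo "rust-analyzer-${arch}-${os}.gz"
}

# Hypothetical helper: download the latest release, unpack it, and mark it executable.
# Assumption: ~/.local/bin is on PATH.
install_rust_analyzer() {
  local dest="$HOME/.local/bin"
  local base="https://github.com/rust-lang/rust-analyzer/releases/latest/download"
  local asset
  asset="$(asset_name "$(uname -s)" "$(uname -m)")" || return 1

  mkdir -p "$dest" || return 1
  # -f fails on HTTP errors; -L follows the redirect to the release asset.
  curl -fL -o "$dest/rust-analyzer.gz" "$base/$asset" || return 1
  # Produces $dest/rust-analyzer, overwriting any previous copy.
  gunzip -f "$dest/rust-analyzer.gz" || return 1
  chmod +x "$dest/rust-analyzer"
}
```

Run `install_rust_analyzer`, then `rust-analyzer --version` to confirm the result. Downloading to a file before unpacking, rather than piping into the final path, keeps a failed download from overwriting a working binary.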

## More Information
- [rust-analyzer Website](https://rust-analyzer.github.io/)
- [GitHub Repository](https://github.com/rust-lang/rust-analyzer)
